# Contributing skills and tools to the agent

One agent, many teams. This file says who owns what and what has to be true before
something new ships. Adapt the names and paths to your repo.

## Who owns what

| Thing | Owner |
| --- | --- |
| The system prompt | The central agent team; nobody else edits it |
| The shared end-to-end eval | The central agent team |
| Review of new skills, tools and evals | The central agent team |
| Each skill and its eval | The domain team, with one named person responsible |
| Each tool | The team that owns the API behind it |

Keep the central team small. Its job is end-to-end quality, not writing every skill.

## Shipping a skill

A skill is ready for review when all of these are true:

- [ ] It has a named owner.
- [ ] Its name is not taken. Two skills with the same name must fail to load, not replace each other.
- [ ] Its description says what the skill covers and when to load it, in one or two sentences.
- [ ] Its description does not overlap with any existing skill's. Read the others first.
- [ ] Hard limits are enforced in tools, not only written in the skill.
- [ ] It ships with its own eval, in the same folder or linked from it.
- [ ] Its eval was run with and without the skill, and the score is better with it.
- [ ] The shared end-to-end eval was run, and its score did not get worse.
- [ ] It adds nothing to the system prompt.
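
Some of these checks can be automated. This is a minimal sketch of the owner, name and
eval checks, assuming a higher score is better. `Skill`, `load_skills`, `review_blockers`,
their parameters and the sample skill are hypothetical, not part of any real loader.

```python
from dataclasses import dataclass


@dataclass(frozen=True)
class Skill:
    # Hypothetical fields: use whatever your skill metadata holds.
    name: str
    owner: str
    path: str


def load_skills(skills: list[Skill]) -> dict[str, Skill]:
    """Index skills by name, raising on a duplicate instead of overwriting."""
    registry: dict[str, Skill] = {}
    for skill in skills:
        existing = registry.get(skill.name)
        if existing is not None:
            # Name both paths so the owners know which skills collide.
            raise ValueError(
                f"Skill name {skill.name!r} is used by {existing.path} and {skill.path}"
            )
        registry[skill.name] = skill
    return registry


def review_blockers(
    skill: Skill,
    score_with: float,
    score_without: float,
    e2e_before: float,
    e2e_after: float,
) -> list[str]:
    """Return the reasons a skill is not ready; an empty list means these checks pass."""
    blockers = []
    if not skill.owner.strip():
        blockers.append("no named owner")
    # Assumption: higher is better. A tie blocks, because the skill has to help.
    if score_with <= score_without:
        blockers.append("skill eval is not better with the skill")
    # A tie passes here: the shared eval only has to not get worse.
    if e2e_after < e2e_before:
        blockers.append("shared end-to-end eval got worse")
    return blockers


# Hypothetical skill and illustrative scores.
refunds = Skill(name="refunds", owner="sam", path="skills/refunds")
print(review_blockers(refunds, 0.8, 0.6, 0.7, 0.7))
```

Description overlap still needs a human reader. If your eval scores are noisy, compare
averages over several runs instead of single scores.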

## Shipping a tool

A tool is ready for review when all of these are true:

- [ ] It does one thing a user wants, not one thing an API offers.
- [ ] Preconditions are checked inside the tool, and the failure message tells the agent
      what to do next.
- [ ] It returns raw data.
- [ ] If it changes something, it is marked as such, so its calls go through approval.
- [ ] Its description says when to use it and does not overlap with another tool's.
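
One way a tool could meet this checklist is sketched here. The order data, the rule that
only processing orders can be cancelled, and the names `Tool`, `mutates`, `cancel_order`
and `call_tool` are all assumptions for illustration, not a real framework's API.

```python
from dataclasses import dataclass
from typing import Any, Callable


@dataclass(frozen=True)
class Tool:
    # Hypothetical tool definition.
    name: str
    description: str
    mutates: bool  # True if a call changes something
    run: Callable[..., dict[str, Any]]


# Hypothetical stand-in for the API behind the tool.
ORDERS = {"A1": {"status": "processing"}, "B2": {"status": "shipped"}}


def cancel_order(order_id: str) -> dict[str, Any]:
    """Cancel an order, checking preconditions before changing anything."""
    order = ORDERS.get(order_id)
    if order is None:
        return {"error": f"No order {order_id}. Ask the user to confirm the order id."}
    # Assumed business rule, enforced here rather than only written in a skill.
    if order["status"] != "processing":
        return {
            "error": f"Order {order_id} is {order['status']} and cannot be cancelled. "
            "Tell the user its current status."
        }
    order["status"] = "cancelled"
    # Raw fields, no formatted prose: the agent decides how to present them.
    return {"order_id": order_id, **order}


def call_tool(
    tool: Tool, approve: Callable[[str, dict[str, Any]], bool], **args: Any
) -> dict[str, Any]:
    """Run a tool, asking for approval first when it is marked as mutating."""
    if tool.mutates and not approve(tool.name, args):
        return {"error": "Not approved. Tell the user nothing was changed."}
    return tool.run(**args)


cancel = Tool(
    name="cancel_order",
    description="Use when the user wants to cancel an order that has not shipped.",
    mutates=True,
    run=cancel_order,
)
print(call_tool(cancel, lambda name, args: True, order_id="B2"))
```

Approval sits in `call_tool`, outside the tool, so a tool author only has to set the marker.
Each error ends with a next step because the agent reads it as its tool result.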

## Asking for a system prompt change

Open a request with the failing eval task that motivates it. The central team will first
try to fix it with a skill, a tool result or a deletion. New sentences in the system prompt
are the last resort.

## Retiring things

- At every model upgrade, each owner reruns the with-and-without test for their skills and
  deletes the ones that no longer help.
- Skills nobody has loaded in a quarter get deleted. `/skill-doctor` shows usage.
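
Both rules can be sketched as one check. It assumes a quarter is 90 days, a higher score is
better, and you can supply each skill's last load date yourself. `retire_reason` and its
parameters are hypothetical, and it does not read `/skill-doctor` output.

```python
from datetime import date, timedelta
from typing import Optional

QUARTER = timedelta(days=90)  # Assumption: adjust to your own calendar.


def retire_reason(
    last_loaded: date,
    today: date,
    score_with: float,
    score_without: float,
) -> Optional[str]:
    """Return why a skill should be deleted, or None to keep it (hypothetical helper)."""
    if today - last_loaded >= QUARTER:
        return "not loaded in a quarter"
    # Scores come from rerunning the eval with and without the skill on the new model.
    if score_with <= score_without:
        return "no longer helps"
    return None


# Illustrative dates and scores: recently loaded, but the scores are tied.
print(retire_reason(date(2025, 3, 1), date(2025, 4, 1), 0.7, 0.7))
```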
