# Single loop plan

Audit date:
Repo and commit (or "not a git repo"):

## Status

- [ ] Verdicts agreed with the person (end of step 0)
- [ ] Main eval agreed and baseline measured (end of step 1)

A new session picks up at the first unticked box in this section. Once both are ticked, it
picks up at the first unticked item in the worklist.
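
The pick-up rule is mechanical, so it can be written down as a minimal sketch. The function
name `next_step` is hypothetical, and the sketch assumes sections keep their `## ` headings
and open boxes keep the unindented `- [ ] ` form used in this file.

```python
def next_step(plan_text):
    """Hypothetical helper: first unticked Status box, else first unticked Worklist item."""
    unticked = {"Status": [], "Worklist": []}
    section = None
    for line in plan_text.splitlines():
        if line.startswith("## "):
            # Track which second-level section the line belongs to.
            section = line[3:].strip()
        elif section in unticked and line.startswith("- [ ] "):
            # Assumption: an open box is an unindented "- [ ] " line.
            unticked[section].append(line[6:].strip())
    # Status boxes come before any worklist item.
    for name in ("Status", "Worklist"):
        if unticked[name]:
            return unticked[name][0]
    return None  # Nothing left unticked in either section.
```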

## Verdicts

| Agent | Verdict | Why, in one sentence | Evidence | Confidence |
| --- | --- | --- | --- | --- |
|  |  |  |  |  |

Glue that goes away as subagents fold into the main agent (routers, classifiers, planners,
context passing):

-

## Prompt notes

What the fold step will need from each prompt: hard limits that belong in tools, persona
to drop, instructions about other agents, and router rules that conflict.

-

## Evals

Filled in during step 1.

| Eval | What it measures | What to do with it |
| --- | --- | --- |
|  |  |  |

Main metric:

Gaps noticed:

Chains with no task (from `chain_coverage.py`):

Break map: which tasks would notice each kind of break. Write "none" where no task would;
each "none" is a gap to raise.

| What could break | Tasks that would notice | Gap, and the task to add |
| --- | --- | --- |
| Dropped handoff |  |  |
| Lost rule |  |  |
| Shortcut |  |  |
| Wrong pick |  |  |
| Unwanted write |  |  |
| Lost thread |  |  |
| Unhappy path |  |  |

Baseline (variant `baseline`). Record tasks completed, latency per task, tokens per task,
model calls per task, and how far the score moved between reps:
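
One way to produce the baseline numbers is sketched here. The function name and the record
fields (`rep`, `complete`, `latency_s`, `tokens`, `model_calls`) are hypothetical, with one
record per task per rep. The sketch also assumes the score is the count of tasks completed
and that movement between reps is the best rep minus the worst.

```python
from collections import defaultdict
from statistics import fmean


def summarize_baseline(runs):
    """Hypothetical helper: runs is a non-empty list, one dict per task per rep."""
    complete = defaultdict(int)
    for run in runs:
        # Adding 0 still creates the key, so a rep with no completions is counted.
        complete[run["rep"]] += 1 if run["complete"] else 0
    scores = list(complete.values())
    return {
        "complete_per_rep": dict(complete),
        # Per-task figures are means over every task in every rep.
        "latency_per_task": fmean(run["latency_s"] for run in runs),
        "tokens_per_task": fmean(run["tokens"] for run in runs),
        "model_calls_per_task": fmean(run["model_calls"] for run in runs),
        # Assumption: movement between reps is the range of the per-rep scores.
        "score_spread": max(scores) - min(scores),
    }
```

The spread shows how much the score moves with nothing changed, which helps when judging
whether a small difference between variants is real.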

## Worklist

One line per change: merges first, then folds, then as-tool changes, with the highest
traffic first inside each group. Each variant is compared with the last one that was kept.
A reverted variant keeps its number and is skipped when choosing what to compare with.
Variants are numbered in the order the changes are made, so leave the variant blank until
a change starts. If the person takes the list out of order, say so here.

- [ ] 1. `<change>` · variant: · compared with: · result:
- [ ] 2. `<change>` · variant: · compared with: · result:
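
The ordering and numbering rules can be sketched as two small functions. The function
names, the `kind` and `traffic` fields, and the `history` format are hypothetical. The
sketch assumes variants are named `v1`, `v2`, and so on, and that a variant is compared
with `baseline` until one has been kept.

```python
# Merges first, then folds, then as-tool changes.
GROUP_ORDER = {"merge": 0, "fold": 1, "as-tool": 2}


def order_worklist(changes):
    """Hypothetical helper: sort by group, then by traffic, highest first."""
    return sorted(changes, key=lambda c: (GROUP_ORDER[c["kind"]], -c["traffic"]))


def next_variant(history):
    """Hypothetical helper: history is (variant, decision) pairs in the order made.

    Returns the name for the next variant and the variant to compare it with.
    """
    kept = [variant for variant, decision in history if decision == "keep"]
    # Assumption: with nothing kept yet, compare with the baseline.
    compare_with = kept[-1] if kept else "baseline"
    # Reverted variants stay in history, so their numbers are never reused.
    return f"v{len(history) + 1}", compare_with
```

For example, if `v1` was kept and `v2` was reverted, the next change is `v3` and is
compared with `v1`.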

## Changes

One section per change, filled in as it is made. Copy this block.

### Item `<n>`: `<change>` (variant `<vN>`, branch or commit)

Comparison with `<last kept variant>`: the table from `compare.py`, and the tokens used
alongside the estimate.

- Tasks that changed score, each with its cause from the trace:
- Tasks that changed route but not score, and what the new route costs:
- What was edited in the main agent's prompt and tool list:
- Checked with no model (unit tests, direct tool calls):
- Reruns, if any (variant names, the commit each side ran on, each task's result over all reps):
- Skipped or not measured:
- Decision (who, when): keep / fix / revert
- Left open after the decision:

## Open questions for owners

-

## Left as it is, and why

-
