---
name: short-kebab-case-name
description: What this covers and when to load it, in the words a user would use. One or two sentences. Must be clearly distinct from every other skill's description.
---

# Name

One or two sentences on what a good result looks like here.

## How to do it

The steps that are not obvious, in order, each with the reason behind it. Name the tools to
use. Leave out anything the model would do without being told.

## Rules and why

- A rule, and the reason for it. Hard limits are enforced in the tools, not by this list.
  List them here anyway so the agent can explain an outcome to the user.
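
A minimal sketch of that split, assuming a hypothetical refund tool: the tool enforces the
limit and returns a reason, and the rule here only describes it. `issue_refund`,
`ToolResult`, and the 5000-cent cap are made up for illustration. Replace or delete this
example in a real skill.

```python
from dataclasses import dataclass

# Assumption: this cap is an illustrative value, not a real policy.
MAX_REFUND_CENTS = 5000


@dataclass(frozen=True)
class ToolResult:
    """Hypothetical result shape: the outcome plus a reason the agent can relay."""

    ok: bool
    reason: str


def issue_refund(amount_cents: int) -> ToolResult:
    """Hypothetical tool. It only checks the cap and does not move any money."""
    # The limit is checked here, so it holds even if the skill is never loaded.
    if amount_cents > MAX_REFUND_CENTS:
        return ToolResult(False, f"over the {MAX_REFUND_CENTS}-cent refund cap")
    return ToolResult(True, "within the refund cap")
```

The matching rule would state the cap and why it exists, so the agent can turn a refusal
into an explanation instead of retrying.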

## Reference

Put long material (policies, tables, specs) in files in this folder and link them here, so
they are read only when needed. For example: `reference/policy.md`.

<!--
Before this ships:
- Owner (a named person):
- Eval that covers it (path):
- With-and-without test: score with the skill ___, without ___. If the scores match, delete the skill.
- Came from subagent / prompt (path at the commit before the fold):
-->
