# Tool: `verb_noun`

Fill this in before writing the code. Write one tool per task the user wants done, not one per API.

**What the user wants when this tool is called:**

**Description the agent sees** (what it does and when to use it, one or two sentences).
Do not use a real ID as an example here or in the inputs, because the agent may quote it
to a user. Describe the ID's format instead:

**Inputs:**

| Name | Type | Notes |
| --- | --- | --- |
|  |  |  |
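
A minimal sketch of a filled-in description and input list, written as a Messages API tool
definition (`name`, `description`, `input_schema`). The `cancel_order` tool, the `order_id`
field, the `ORD-` ID format, and the `contains_literal_id` helper are all hypothetical.

```python
import json
import re

# Hypothetical tool: the tool name, input field, and ID format are sample data.
CANCEL_ORDER_SPEC = {
    "name": "cancel_order",
    "description": (
        "Cancel an order that has not shipped yet. "
        "Use when the user asks to cancel a purchase."
    ),
    "input_schema": {
        "type": "object",
        "properties": {
            "order_id": {
                "type": "string",
                # Describes the format in words; gives no sample value to quote.
                "description": "Order ID: the prefix ORD- followed by eight digits.",
                "pattern": "^ORD-[0-9]{8}$",
            },
        },
        "required": ["order_id"],
    },
}


def contains_literal_id(spec: dict) -> bool:
    """Hypothetical lint: True if the spec text contains a concrete ORD- ID."""
    return re.search(r"ORD-[0-9]{8}", json.dumps(spec)) is not None
```

A check like `contains_literal_id` could run in tests to catch a concrete ID pasted into the
description or the input notes.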

**APIs it wraps** (in call order):
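
A sketch of one tool wrapping several API calls in a fixed order, so the agent makes one
call per user task. `FakeShopApi`, its three methods, and `cancel_order` are hypothetical
stand-ins for whatever backend the real tool talks to.

```python
class FakeShopApi:
    """Hypothetical in-memory backend that records the order of calls."""

    def __init__(self) -> None:
        self.calls: list[str] = []

    def get_order(self, order_id: str) -> dict:
        self.calls.append("get_order")
        return {"id": order_id, "total_cents": 2500}  # placeholder data

    def mark_cancelled(self, order_id: str) -> dict:
        self.calls.append("mark_cancelled")
        return {"id": order_id, "status": "cancelled"}

    def issue_refund(self, order_id: str, amount_cents: int) -> dict:
        self.calls.append("issue_refund")
        return {"order_id": order_id, "amount_cents": amount_cents}


def cancel_order(api: FakeShopApi, order_id: str) -> dict:
    """Hypothetical tool: one user task, three API calls in sequence."""
    order = api.get_order(order_id)  # 1. read the amount to refund
    cancellation = api.mark_cancelled(order_id)  # 2. stop the order
    refund = api.issue_refund(order_id, order["total_cents"])  # 3. refund it
    return {"cancellation": cancellation, "refund": refund}
```

Keeping the sequence inside the tool means the agent cannot skip a step or run the steps
out of order.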

**Preconditions checked inside the tool**, and the message returned when one fails. Write
the message so the agent can act on it or explain it to the user:

| Check | Message returned |
| --- | --- |
|  |  |
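
A minimal sketch of precondition checks that return an actionable message, assuming a
hypothetical order-cancellation tool. The `check_can_cancel` helper, the `status` field,
its values, and the message wording are illustrative assumptions.

```python
from typing import Optional


def check_can_cancel(order: Optional[dict]) -> Optional[str]:
    """Hypothetical check: return a failure message, or None if all checks pass."""
    if order is None:
        # Tells the agent what to do next, not just that something failed.
        return "No order matches that ID. Ask the user to confirm the order ID."
    if order["status"] == "cancelled":
        return "This order is already cancelled. Tell the user no action is needed."
    if order["status"] == "shipped":
        # Gives the reason, so the agent can explain it to the user.
        return "This order has shipped, so it can no longer be cancelled."
    return None
```

Each `if` branch corresponds to one row of the table: the condition is the check and the
returned string is the message.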

**Returns:** the raw data the agent needs, not a summary.
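
A sketch of returning raw fields instead of a prose summary. The `order_result` helper and
the field names are hypothetical; the idea is to select the fields the agent needs and pass
their values through unchanged.

```python
# Hypothetical list of fields the agent needs from the backend record.
NEEDED_FIELDS = ("id", "status", "total_cents", "items")


def order_result(record: dict) -> dict:
    """Keep only the needed fields, with their values left as the backend sent them."""
    return {field: record[field] for field in NEEDED_FIELDS}
```

A summary such as "the order has two items" drops the item names and the total, which the
agent may need for a follow-up question.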

**Changes something?** yes / no. If yes, calls to this tool go through the harness's approval step.
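
A minimal sketch of how a yes / no answer here could drive an approval gate. `Tool`,
`changes_state`, `dispatch`, and the `approve` callback are hypothetical names, not the
harness's actual interface.

```python
from dataclasses import dataclass
from typing import Callable


@dataclass(frozen=True)
class Tool:
    """Hypothetical tool record; changes_state mirrors the yes / no answer."""

    name: str
    run: Callable[..., dict]
    changes_state: bool


def dispatch(tool: Tool, args: dict, approve: Callable[[str, dict], bool]) -> dict:
    """Run read-only tools directly; run state-changing tools only once approved."""
    if tool.changes_state and not approve(tool.name, args):
        # The tool body never runs when approval is denied.
        return {"ok": False, "message": f"{tool.name} was not approved. Nothing changed."}
    return tool.run(**args)
```

In this sketch the gate lives in the dispatcher rather than in each tool, so a tool only
has to declare the flag correctly.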

**Replaces:** the subagent tools or prompt rules this tool makes unnecessary.
